# Computer and Browser Use with Claude

> [!CAUTION]
> **This is a reference implementation for instructional purposes only.**
>
> Running this agent outside of a virtual machine is **strongly discouraged**.
> The agent has full control of your mouse, keyboard, and screen. There are
> **no safeguards** against it taking screenshots that contain sensitive
> information and uploading them to the API, deleting or overwriting important
> data, or opening and operating any application on your machine.
>
> Run it inside a disposable macOS VM. [UTM](https://mac.getutm.app/) and
> [Parallels](https://www.parallels.com/) both support macOS guests; we use
> these tools internally for this purpose but are not affiliated with either
> project or company in any way and do not endorse them over alternatives.
>
> If you want computer-use functionality with built-in safeguards and
> user-in-the-loop controls rather than a teaching scaffold, use
> [**Cowork**](https://claude.ai/downloads).

This repository is a **reference implementation**: it is meant to be read,
understood, and modified for your own use case rather than imported as a
library or treated as a production-ready SDK. It pairs with the companion
[computer-use best-practices guide](https://claude.com/blog/best-practices-for-computer-and-browser-use-with-claude),
and the two are intended to be read side by side.

It targets **macOS only**. Key handling, the `pyautogui` backend, and
`sandbox-exec` are all Mac-specific; a containerized or Linux variant is
out of scope here. If you want a minimal containerized starting point
instead, see the [Computer Use Demo](../computer-use-demo) (Docker + X11
desktop) or the [Browser Use Demo](../browser-use-demo) (Docker +
Playwright, browser-only) elsewhere in this repository.

The demo itself is a focused, pedagogical example of Claude computer use on
**macOS**, running **locally** (no Docker), with:

- Explicitly defined tools: every computer-use and browser-use tool the model
  sees is fully specified in `computer_use/tools/`, so you can read the exact
  name, description, and JSON schema that go into the API call.
- Correct screenshot sizing: `computer_use/image.py` ports the API's
  reference resize so the model sees exactly the pixels you send and click
  coordinates stay accurate.
- Batch tools: `computer_batch` / `browser_batch` let the model chain
  predictable actions in one turn. Batching can meaningfully reduce latency
  and cost on workloads where the model can confidently plan several steps
  ahead; the demo nudges toward it via the `BATCH_REMINDER` appended after a
  lone single-action call.
- Sandboxed `bash` / `python` via `sandbox-exec` (profile in `sandbox/`).
- Trajectory recording (`runs/…`) and a Streamlit viewer.
- A FastAPI debug panel for exercising tools by hand.

> [!TIP]
> **Quickstart**
>
> Using [Claude Code](https://claude.ai/code)? Open this folder in it and run
> **`/first-run`** for a guided walkthrough.
>
> Otherwise, the three commands you need are:
>
> ```bash
> python -m pip install -r requirements.txt && python -m playwright install chromium
> echo "ANTHROPIC_API_KEY=<YOUR API KEY HERE>" > .env
> python -m computer_use "open TextEdit and type hello world"
> ```
>
> This task will move your real mouse and keyboard; read the
> [caution block](#computer-and-browser-use-with-claude) at the top of this
> file before running it. See [Installation](#installation) for the full setup
> (including the Python 3.11+ requirement).

## Installation

Requires **Python 3.11+**. The `python3` that ships with macOS is 3.9 and
will not work; install a newer interpreter first (for example
`brew install python@3.13`, or the installer from
[python.org](https://www.python.org/downloads/)) and use that to create the
virtual environment below.

```bash
# Replace `python3.13` with whatever 3.11+ interpreter you installed.
python3.13 -m venv .venv
source .venv/bin/activate

python -m pip install --upgrade pip
python -m pip install -r requirements.txt

# Download a headless Chromium for the `browser` tool (one-time, ~150 MB):
python -m playwright install chromium
```

<details>
<summary>Or with <code>uv</code> (faster)</summary>

```bash
uv sync
uv run playwright install chromium
```

The rest of this README shows plain `python ...` commands; with uv installed
you can prefix any of them with `uv run` instead of activating the venv.
</details>

Grant your terminal **Screen Recording** (for screenshots) and
**Accessibility** (for mouse/keyboard control) in System Settings → Privacy &
Security, then fully quit and reopen the terminal so macOS picks up the
change. The agent's preflight will open these panes for you on the first run;
to jump there yourself:

```bash
open "x-apple.systempreferences:com.apple.preference.security?Privacy_ScreenCapture"
open "x-apple.systempreferences:com.apple.preference.security?Privacy_Accessibility"
```

<p>
  <img src="docs/images/screen-recording-permissions.jpg" alt="Screen &amp; System Audio Recording pane in System Settings" width="49%">
  <img src="docs/images/accessibility-permissions.jpg" alt="Accessibility pane in System Settings" width="49%">
</p>

On macOS 15 (Sequoia) and later you will also see a separate **"bypass the
system private window picker"** dialog the first time the agent takes a
screenshot, and roughly once a month thereafter. This is a macOS-level
reauthorization for legacy screen-capture APIs and is independent of the
toggle above; click **Allow**.

Set your API key by either exporting it or putting it in a `.env` file at the
repo root (copy `.env.example`):

```bash
cp .env.example .env  # then edit .env
# or: export ANTHROPIC_API_KEY=...
```

## Run the agent

```bash
python -m computer_use "open TextEdit and type hello world"
```

A browser-only example (handy when you do not want the agent touching your
desktop; this disables the `computer` tool entirely):

```bash
CU_ENABLE_COMPUTER_USE_TOOLS=false python -m computer_use \
  "Navigate to https://en.wikipedia.org/wiki/Special:Random three times, \
   take a screenshot each time, then summarize what you saw."
```

Either command starts an interactive session. After printing the safety banner
and checking macOS permissions, the agent enters a loop:

1. The model's response **streams to your terminal live**: thinking in dim
   gray, assistant text in normal weight, and each tool call as a cyan
   `→ computer({"action": "screenshot"})` line.
2. The loop runs the requested tool against your real machine (takes a
   screenshot, moves the mouse, types, launches an app, etc.) and prints the
   result as a yellow `← computer: [image 105KB]` line.
3. A dim `[usage] in=… cache_read=… out=… | cache_eff=…% | 12.3s` line shows
   token counts and prompt-cache efficiency for that turn.
4. Steps 1-3 repeat until the model stops calling tools, at which point you
   get a `you >` prompt for a follow-up message. Press Ctrl-C at any time to
   interrupt the current turn and drop to that prompt; an empty line exits.
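
Stripped of streaming, rendering, and retries, the control flow of these steps
is small. Here is a minimal sketch, not the code in `loop.py`: `run_turns`,
`call_model`, and `run_tool` are hypothetical names, and a scripted list of
responses stands in for the API.

```python
from collections.abc import Callable


def run_turns(
    call_model: Callable[[list[dict]], list[dict]],  # hypothetical API stand-in
    run_tool: Callable[[str, dict], str],  # hypothetical tool executor
    messages: list[dict],
    max_iters: int = 10,
) -> list[dict]:
    """Alternate model calls and tool runs until the model stops calling tools."""
    for _ in range(max_iters):
        blocks = call_model(messages)
        messages.append({"role": "assistant", "content": blocks})
        calls = [b for b in blocks if b["type"] == "tool_use"]
        if not calls:
            break  # no tool calls left: hand control back to the user
        results = [
            {
                "type": "tool_result",
                "tool_use_id": call["id"],
                "content": run_tool(call["name"], call["input"]),
            }
            for call in calls
        ]
        # Tool results go back to the model as the next user message.
        messages.append({"role": "user", "content": results})
    return messages


# Scripted responses: one tool call, then a plain-text answer.
script = iter([
    [{"type": "tool_use", "id": "t1", "name": "computer",
      "input": {"action": "screenshot"}}],
    [{"type": "text", "text": "Done."}],
])
history = run_turns(
    lambda msgs: next(script),
    lambda name, args: f"ran {name}",
    [{"role": "user", "content": "take a screenshot"}],
)
print([m["role"] for m in history])  # ['user', 'assistant', 'user', 'assistant']
```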

<p align="center">
  <img src="docs/images/hello-world-example.jpg" alt="Terminal output of the agent running the TextEdit hello-world task" width="800">
</p>

Everything the agent sends or receives is also written to
`runs/<timestamp>/` as a JSONL transcript plus the JPEG screenshots, so you
can replay it later in the viewer.

Useful flags: `--model {claude-haiku-4-5,claude-sonnet-4-6,claude-opus-4-6,claude-opus-4-7}`,
`--thinking {off,low,medium,high,max}`, `--max-iters N`, `--skip-preflight`.

## View a trajectory

```bash
python -m streamlit run dev_ui/trajectory_viewer/app.py
```

Opens a browser tab with every run listed in the sidebar (newest first). The
main pane renders the selected run as a chat transcript: user messages,
assistant thinking (collapsible), assistant text, each tool call as a code
block, and each tool result as an expanded panel with its text output and
screenshot inline. This is the easiest way to inspect what the model actually
saw and decided after the fact.

<p align="center">
  <img src="docs/images/trajectory-viewer.jpg" alt="Trajectory viewer rendering the hello-world run" width="700">
</p>

## Localization demo

```bash
python -m uvicorn dev_ui.localization_demo.server:app --reload --port 8001
# open http://127.0.0.1:8001
```

A minimal starter for click-style localization, intended to make the
resize/rescale pipeline concrete. Upload any image, type a description ("the
blue Submit button"), and the server: (1) resizes the image with
`target_image_size()` so the API will not resize it again, (2) sends it with a
single `point_at` tool and `tool_choice` forcing, (3) takes the model's
`(x, y)` (which is in the *resized* image's coordinate space), and (4) scales
it back to your original with `x * orig_w / sent_w` (and likewise for `y`,
using the heights). The page shows both
images side by side with a marker on each so you can see the two coordinate
spaces. The whole flow is ~100 lines in `dev_ui/localization_demo/server.py`.
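
The coordinate round trip in steps (1) and (4) can be sketched as follows.
`fit_long_edge` is a hypothetical, simplified stand-in for
`target_image_size()` (it only caps the long edge, here at the 2576 px limit of
high-resolution-tier models); `to_original` is also a hypothetical name.

```python
def fit_long_edge(width: int, height: int, max_edge: int) -> tuple[int, int]:
    """Hypothetical resize rule: shrink so the long edge fits, never upscale."""
    scale = min(1.0, max_edge / max(width, height))
    return round(width * scale), round(height * scale)


def to_original(
    point: tuple[int, int], sent: tuple[int, int], orig: tuple[int, int]
) -> tuple[int, int]:
    """Map a point from the sent image's space back to the original's."""
    (x, y), (sent_w, sent_h), (orig_w, orig_h) = point, sent, orig
    # Scale each axis separately, since rounding can shift the aspect ratio.
    return round(x * orig_w / sent_w), round(y * orig_h / sent_h)


orig = (3840, 2160)
sent = fit_long_edge(*orig, max_edge=2576)  # high-resolution-tier edge limit
print(sent)  # (2576, 1449)
print(to_original((1288, 483), sent, orig))  # (1920, 720)
```

The mapping is only right if `sent` is the size the model actually saw, which
is why the resize happens client-side before the request.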

<p align="center">
  <img src="docs/images/localization-demo.jpg" alt="Localization demo locating the Chrome icon in an uploaded screenshot" width="700">
</p>

## Tool panel

```bash
python -m uvicorn dev_ui.tool_panel.server:app --reload
# open http://127.0.0.1:8000
```

A single page for exercising tools by hand without the model in the loop.
Each tool gets a form auto-generated from its `input_schema`; fill in the
fields, set a countdown delay (so you have time to switch focus to the target
window before the action fires), and hit Run. The result pane shows the
returned JSON and any screenshot inline. Clicking on a screenshot fills the
nearest `coordinate` field with the image-pixel position you clicked and
displays the corresponding screen-pixel position, which is the fastest way to
sanity-check coordinate scaling. A red banner appears if Screen Recording or
Accessibility permissions are missing.
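
One plausible way to derive a form from an `input_schema` is to map each
property to a widget. This is a sketch, not the panel's code: `form_fields`,
the widget names, and the sample schema are all hypothetical, and it assumes
each property declares a single JSON Schema `type`.

```python
# Hypothetical mapping from JSON Schema type to form widget.
WIDGETS = {"integer": "number", "number": "number", "boolean": "checkbox"}


def form_fields(input_schema: dict) -> list[tuple[str, str, bool]]:
    """Return (name, widget, required) for each property in the schema."""
    required = set(input_schema.get("required", []))
    result = []
    for name, spec in input_schema.get("properties", {}).items():
        # Enums become dropdowns; unmapped types fall back to a text box.
        widget = "select" if "enum" in spec else WIDGETS.get(spec.get("type"), "text")
        result.append((name, widget, name in required))
    return result


# Made-up schema, loosely shaped like a screen-control tool.
schema = {
    "type": "object",
    "properties": {
        "action": {"type": "string", "enum": ["screenshot", "left_click"]},
        "coordinate": {"type": "array", "items": {"type": "integer"}},
    },
    "required": ["action"],
}
print(form_fields(schema))
# [('action', 'select', True), ('coordinate', 'text', False)]
```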

<p align="center">
  <img src="docs/images/tool-panel.jpg" alt="Tool panel with per-tool forms on the left and a screenshot result on the right" width="700">
</p>

## Configuration

All tunable knobs live on the `Config` dataclass in `constants.py`. The active
instance is `constants.cfg`; the rest of the codebase reads `cfg.<field>` so
there is one source of truth. You can override any field without editing the
file (later wins):

1. **TOML file**: copy `config.example.toml`, set the fields you want, and
   point `CU_CONFIG` at it.
2. **Per-field env vars**: `CU_<FIELD_NAME>=value`. These layer on top of the
   TOML file.

Both `CU_CONFIG` and the per-field variables can be set in `.env` or in your
shell. Examples:

```bash
# one-off: turn off browser tools and bump JPEG quality
CU_ENABLE_BROWSER_USE_TOOLS=false CU_JPEG_QUALITY=85 \
  python -m computer_use "open Notes and type hello"

# pin a viewport via env var (string is coerced to a tuple)
CU_BROWSER_VIEWPORT=1280x720 python -m computer_use "..."

# or keep a config.toml and point at it from .env
#   .env:      CU_CONFIG=config.toml
#   config.toml:
#     enable_advisor_tool = true
#     image_prune_strategy = "none"
#     extra_models = ["some-beta-model"]
```

String values are coerced to the declared field type (`"true"`→`True`,
`"80"`→`80`, `"1280x720"`→`(1280, 720)`, `"none"`→`None` for optional ints).

### Feature toggles at a glance

| Field | Default | What it does |
|---|---|---|
| `enable_computer_use_tools` | `true` | `computer`, `computer_batch`, `open_application` (pyautogui screen control). At least one of this and `enable_browser_use_tools` must be on. |
| `enable_browser_use_tools` | `true` | `browser`, `browser_batch` (headless Playwright). |
| `enable_editor_tool` | `true` | `editor` (view/create/str_replace/insert) confined to the per-run scratch dir; bash/python share the same workspace. Also adds the TODO.md guidance to the system prompt. |
| `enable_advisor_tool` | `false` | Server-side advisor: the executor model can consult `advisor_model` (Opus by default) mid-generation. See [Advisor tool](#advisor-tool-experimental). |
| `enable_autocompaction` | `true` | Server-side `compact_20260112`: when input tokens cross `autocompaction_trigger_tokens`, the server summarizes older context. Only applied on supported models (Sonnet/Opus). |
| `image_prune_strategy` | `"interval"` | `"none"` keeps every screenshot; `"simple"` keeps the last N (cache-hostile); `"interval"` keeps the prefix stable for `image_prune_interval` turns. See [Effective caching and context pruning](#effective-caching-and-context-pruning). |
| `print_usage` | `true` | Per-turn `[usage]` line with token counts and cache efficiency. |
| `extra_models` | `()` | Additional model IDs accepted by `--model` (older or beta models not in the built-in enum). |

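Most other fields on `Config` are numeric tunables (retry counts, JPEG quality,
viewport size, advisor caps, etc.); non-numeric ones such as `provider` and
`use_hosted_computer_tool` are covered in their own sections. See the comments
on each field in `constants.py`.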

## Explicit tools vs. the hosted `computer` tool

By default this demo defines every tool explicitly: the `computer` tool's
name, description, and JSON schema are all in
`computer_use/tools/computer.py`, so you can read and edit exactly what the
model sees without any server-side defaults in the way. That is the point of a
reference implementation.

The trade-off is safety classifier coverage. The API runs computer-use-specific
safety classifiers (including prompt-injection detection on screenshot
content) **only** when the request declares the Anthropic-defined computer
tool. With the explicit schema, your request is on the generic safety path and
you must rely on your own prompt-injection mitigations (the system prompt's
instructions, the VM isolation recommended at the top of this README, and your
own monitoring).

If you want those classifiers without giving up the rest of the demo, set
`cfg.use_hosted_computer_tool = True` (or `CU_USE_HOSTED_COMPUTER_TOOL=true`).
Only the `computer` tool's *declaration* changes; `computer_batch`, `browser`,
`bash`, and the rest stay explicit, and every tool still executes here.

On the first-party API the hosted declaration is the computer **toolset**,
`{"type": "computer_toolset_20260801"}`: a single nameless entry that
declares one member tool per action, with no beta header and no display size
(coordinates are in screenshot pixels either way, and the screenshots you send
establish that frame). Three things about the toolset are worth knowing when
you write your own loop, and this repo's `loop.py` shows each:

- **Member calls are ordinary `tool_use` blocks named after the action**
  (`left_click`, `zoom`, …) with `toolset_name: "computer"` and no `action`
  field in the input. `ToolCollection.run` routes on `(toolset_name, name)`
  and folds the name back into `action`, so the explicit `ComputerTool` serves
  both declarations. Every member (including `zoom`, which the toolset
  enables by default) is implemented there.
- **A turn may carry several member calls.** They run sequentially in block
  order; after the first failure the rest are answered with
  `is_error: true` and the contract's `"Not executed: …"` text rather than run,
  since each later action assumed the earlier one worked. (This is the batching
  `computer_batch` provides for the explicit tool, done natively.)
- **Each member's `tool_result` must carry the same `toolset_name`** as its
  `tool_use`; results for ordinary tools must not. `_tool_result_block` stamps
  it, including on the `[interrupted by user]` results a Ctrl-C fills in.
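
The three rules above fit in one small dispatcher. A minimal sketch, not the
code in `loop.py`: `run_calls`, `execute`, and `fake_execute` are hypothetical,
tool failures are assumed to surface as `RuntimeError`, only a member failure is
assumed to stop later members, and the skip message is left abbreviated as it
is above.

```python
from collections.abc import Callable

NOT_EXECUTED = "Not executed: …"  # abbreviated; use the contract's full text


def run_calls(calls: list[dict], execute: Callable[[str, dict], str]) -> list[dict]:
    """Hypothetical dispatcher: run tool_use blocks in order, build results."""
    results, member_failed = [], False
    for call in calls:
        toolset = call.get("toolset_name")
        is_member = toolset == "computer"
        if is_member and member_failed:
            text, is_error = NOT_EXECUTED, True  # skip: an earlier member failed
        else:
            name, args = call["name"], call["input"]
            if is_member:
                # Fold the member name back into the explicit tool's `action`.
                name, args = "computer", {**args, "action": name}
            try:
                text, is_error = execute(name, args), False
            except RuntimeError as exc:  # assumed failure signal
                text, is_error = str(exc), True
                member_failed = member_failed or is_member
        block = {"type": "tool_result", "tool_use_id": call["id"], "content": text}
        if is_error:
            block["is_error"] = True
        if toolset is not None:
            block["toolset_name"] = toolset  # members only, never ordinary tools
        results.append(block)
    return results


def fake_execute(name: str, args: dict) -> str:
    """Hypothetical executor in which `zoom` always fails."""
    if args.get("action") == "zoom":
        raise RuntimeError("zoom failed")
    return "ok"


calls = [
    {"id": str(i), "name": action, "toolset_name": "computer", "input": {}}
    for i, action in enumerate(["left_click", "zoom", "left_click"])
]
print([r["content"] for r in run_calls(calls, fake_execute)])
# ['ok', 'zoom failed', 'Not executed: …']
```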

Vertex and Bedrock do not serve the toolset yet, so with those providers hosted
mode falls back to the dated `computer_20250124` tool plus its beta header
(`Config.hosted_computer` picks the declaration). The model then calls it as
`name: "computer"` with `input.action`, the same shape the explicit tool uses.
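
The provider switch could look roughly like the sketch below.
`hosted_declaration` is a hypothetical name, and the display-size fields and
the beta header string for the dated tool are assumptions to check against the
current API documentation.

```python
def hosted_declaration(
    provider: str, width: int, height: int
) -> tuple[dict, list[str]]:
    """Hypothetical helper: return (tool entry, beta headers) for hosted mode."""
    if provider == "anthropic":
        # Toolset: nameless, no display size, no beta header.
        return {"type": "computer_toolset_20260801"}, []
    # Vertex / Bedrock fallback. Field names and header value are assumptions.
    tool = {
        "type": "computer_20250124",
        "name": "computer",
        "display_width_px": width,
        "display_height_px": height,
    }
    return tool, ["computer-use-2025-01-24"]


print(hosted_declaration("anthropic", 1280, 800))
# ({'type': 'computer_toolset_20260801'}, [])
```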

## Providers

`cfg.provider` selects the API surface: `"anthropic"` (default, first-party),
`"vertex"` (Google Cloud, via `AnthropicVertex`), or `"bedrock"` (AWS, via
`AnthropicBedrock`). See `.env.example` for the credentials each one expects.
Vertex and Bedrock also need the SDK's optional dependencies, which
`requirements.txt` does not include: `pip install "anthropic[vertex]"` or
`pip install "anthropic[bedrock]"`.

Vertex and Bedrock impose a request-body size cap that the first-party API
does not. The demo enforces a conservative threshold (18 MB on Vertex, 11 MB
on Bedrock) inside the image pruner: if the serialized message list exceeds
the cap, it force-prunes to `cfg.image_prune_min` images and resets the
interval cycle so subsequent turns start small.
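
A minimal sketch of that check, assuming decimal megabytes and a flat list of
content blocks instead of nested messages; `enforce_size_cap` and the
placeholder text are hypothetical.

```python
import json

SIZE_CAPS = {"vertex": 18_000_000, "bedrock": 11_000_000}  # bytes, decimal MB assumed
PLACEHOLDER = {"type": "text", "text": "[image removed]"}  # hypothetical wording


def enforce_size_cap(
    blocks: list[dict], provider: str, keep: int
) -> tuple[list[dict], bool]:
    """Return (blocks, pruned); on overflow keep only the newest `keep` images."""
    cap = SIZE_CAPS.get(provider)
    if cap is None or len(json.dumps(blocks).encode()) <= cap:
        return blocks, False
    images = [i for i, b in enumerate(blocks) if b["type"] == "image"]
    drop = set(images[: max(len(images) - keep, 0)])  # oldest images go first
    return [PLACEHOLDER if i in drop else b for i, b in enumerate(blocks)], True


# Five fake 3 MB images: under the Vertex cap, over the Bedrock cap.
blocks = [{"type": "image", "data": "x" * 3_000_000} for _ in range(5)]
for provider in ("vertex", "bedrock"):
    kept, pruned = enforce_size_cap(blocks, provider, keep=3)
    print(provider, pruned, sum(b["type"] == "image" for b in kept))
# vertex False 5
# bedrock True 3
```

A caller would use the `pruned` flag as its cue to reset the interval cycle.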

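The advisor tool and server-side autocompaction are first-party-only beta
features. Enabling either with `provider != "anthropic"` raises a `ValueError`
at startup that names the conflicting setting; set it to `False` (or switch
provider) to proceed. Since `enable_autocompaction` defaults to `true`, expect
to turn it off (`CU_ENABLE_AUTOCOMPACTION=false`) when using Vertex or Bedrock.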

## Effective caching and context pruning

A computer-use trajectory accumulates a screenshot on almost every turn, and
each screenshot is roughly 1,500 input tokens. After 30 turns the image
history alone is ~45k tokens that you re-send (and pay for) on every API
call. Two mechanisms in this repo keep that under control:

**Prompt caching.** `loop.py` puts a `cache_control: {"type": "ephemeral"}`
breakpoint on the system prompt and another on the final tool-result block of
the most recent user turn. On the next call the API can serve everything up
to that breakpoint from cache (~10% of the input-token price and noticeably
lower latency). The `[usage]` line printed each turn shows `cache_read` vs
`in` so you can watch the hit rate.
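
Placing those two breakpoints can be sketched as below. `add_breakpoints` is a
hypothetical helper rather than the code in `loop.py`, and the sample history
is made up.

```python
import copy


def add_breakpoints(
    system_text: str, messages: list[dict]
) -> tuple[list[dict], list[dict]]:
    """Hypothetical helper: mark the system prompt and the newest tool result."""
    system = [
        {"type": "text", "text": system_text, "cache_control": {"type": "ephemeral"}}
    ]
    messages = copy.deepcopy(messages)  # leave the stored history unmarked
    last_user = next((m for m in reversed(messages) if m["role"] == "user"), None)
    if last_user is not None and isinstance(last_user["content"], list):
        results = [b for b in last_user["content"] if b["type"] == "tool_result"]
        if results:
            results[-1]["cache_control"] = {"type": "ephemeral"}
    return system, messages


history = [
    {"role": "user", "content": [
        {"type": "tool_result", "tool_use_id": "a", "content": "first"},
        {"type": "tool_result", "tool_use_id": "b", "content": "second"},
    ]},
]
system, request_messages = add_breakpoints("You control a Mac.", history)
print(["cache_control" in b for b in request_messages[0]["content"]])  # [False, True]
```

Marking a per-request copy keeps breakpoints from earlier turns from piling up
in the stored history, which matters because the API limits how many one
request may carry.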

**Image pruning.** Prompt caching only helps if the *prefix* of the request
is byte-identical between calls. The naive way to bound screenshot history
("keep the last N images, replace older ones with a placeholder") changes
which image gets replaced on every single turn once you exceed N, so the
prefix changes every turn and the cache misses every turn.

`cfg.image_prune_strategy = "interval"` (the default, see
`computer_use/formatters.py`) avoids this by letting the kept-image count
*step* from `cfg.image_prune_min` up to
`cfg.image_prune_min + cfg.image_prune_interval - 1` and then drop back. For
`cfg.image_prune_interval` consecutive turns the *same* old images map to the
*same* placeholder text, the prefix stays identical, and the cache keeps
hitting. You pay to re-cache the history once every `cfg.image_prune_interval`
turns instead of on every turn. Set the strategy to `"none"` to disable pruning
entirely, or to `"simple"` to see the cache-hostile behavior for comparison.
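
One way to get that stepping pattern is to drop old images only in whole
multiples of the interval. A minimal sketch, assuming one screenshot per turn;
the function names are hypothetical, the interval of 4 is shrunk from the
default for readability, and `formatters.py` may compute this differently.

```python
def dropped_interval(total: int, prune_min: int, interval: int) -> int:
    """Hypothetical: oldest images to replace, in whole multiples of `interval`."""
    return max(0, (total - prune_min) // interval) * interval


def dropped_simple(total: int, keep: int) -> int:
    """Hypothetical: replace everything except the last `keep` images."""
    return max(0, total - keep)


def prefix_changes(dropped: list[int]) -> int:
    """Count turns where the replaced set differs from the previous turn's."""
    return sum(a != b for a, b in zip(dropped, dropped[1:]))


turns = range(1, 13)  # assumed: turn n has n screenshots in history
interval = [dropped_interval(n, prune_min=3, interval=4) for n in turns]
simple = [dropped_simple(n, keep=3) for n in turns]

print([n - d for n, d in zip(turns, interval)])  # kept images per turn
# [1, 2, 3, 4, 5, 6, 3, 4, 5, 6, 3, 4]
print(prefix_changes(interval), prefix_changes(simple))  # 2 9
```

Each prefix change invalidates the cache from the first replaced image onward,
so this toy run pays for 2 invalidations instead of 9.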

### Pruning vs. server-side context summarization

`cfg.enable_autocompaction` turns on the API's server-side context-management
edit: once total input tokens cross `cfg.autocompaction_trigger_tokens`, the
server runs a separate sub-call that condenses the conversation so far into a
short summary block, and the client drops everything before that block on the
next turn. Pruning and summarization both bound context size, but they trade
off differently:

- **Summarization is the more expensive event.** It is a full extra API turn
  (the entire conversation goes in, a multi-paragraph summary comes out) and
  the next turn starts with a cold cache because the prefix is brand new. By
  comparison, an interval-prune rollover only re-processes the suffix that
  changed and produces no output tokens. Pruning is much faster and cheaper in
  the short run but may cost more across many future turns, because it never
  deletes user or assistant messages and those keep accumulating.
- **Summarization preserves more information.** A summary keeps a textual
  account of what happened; pruning just deletes old screenshots outright.
  That is why `cfg.image_prune_min` matters: keep it high enough that the
  model still has the visual context it needs after a rollover.
- **Pruning is only worth it if it actually prevents a summarization.** Since
  cache reads are roughly an order of magnitude cheaper than uncached input,
  carrying an already-cached screenshot for another turn costs almost nothing,
  while dropping it forces a re-cache of everything that sat after it. The
  saving from dropping an image only pays back the invalidation after that
  image would otherwise have been read on the order of ten more times. On
  short, screenshot-light tasks that never approach the summarization trigger,
  the cheapest setting is therefore "do not prune at all": you pay the small
  cache-read cost of the extra images and avoid both kinds of disruption.
- **Pruning wins on long, screenshot-heavy tasks.** When images alone would
  push you over the trigger, one inexpensive rollover every
  `cfg.image_prune_interval` images is much cheaper than letting the
  conversation hit summarization. That is also where latency diverges most:
  the summarization sub-call's output tokens are slow to generate, so a
  rollover is dramatically faster than a summarization even when their dollar
  costs are close.
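
The "on the order of ten more times" figure follows from a rough break-even
estimate. The symbols are introduced for this sketch: $I$ is the
number of image tokens dropped, $S$ the number of cached tokens after them that
must be re-cached, and $r$ and $w$ the cache-read and re-cache prices relative
to uncached input. Dropping saves $rI$ on each of the next $n$ turns and costs
an extra $(w - r)S$ once, so it pays off when

$$
n \, r I > (w - r) S \quad\Longleftrightarrow\quad n > \frac{w - r}{r} \cdot \frac{S}{I}.
$$

With $r \approx 0.1$, $w = 1.25$ (the 5-minute cache-write price), and
$S \approx I$, this gives $n > 11.5$. A higher cache-write price ($w = 2$ for
the 1-hour cache) or a longer suffix raises the threshold,
while dropping many images in one rollover (large $I$) lowers it.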

The defaults (`image_prune_min=3`, `image_prune_interval=40`,
`autocompaction_trigger_tokens=150_000`) are tuned so that screenshot-heavy
runs prune before they ever reach the summarization trigger, while
screenshot-light runs do neither. If your workload is consistently short, set
`image_prune_strategy="none"` and let summarization act as a rare safety net;
if it is consistently long and visual, lower `image_prune_interval` and keep
summarization for the text that pruning cannot remove.

## Advisor tool (Experimental)

The advisor is not a general recommendation; try it on your own workload to
see whether the quality gain justifies the extra cost and latency.
Set `enable_advisor_tool = true` (via `CU_ENABLE_ADVISOR_TOOL=true` or your
`config.toml`) to let the executor model consult a more capable advisor model
(Opus by default) for strategic guidance mid-generation. This is the one tool
in this repo that is **not** defined in `computer_use/tools/`: it runs
entirely on Anthropic's side and there is no client-side `execute()`. The
loop declares it in the `tools` array, appends an advisor-usage section to
the system prompt (timing guidance plus how to weigh the advice), renders the
advice in dim text when it arrives, and round-trips the result blocks on
subsequent turns. Every `cfg.advisor_reminder_interval` turns without an
advisor call, a short reminder is appended to a tool result.

Related config fields: `advisor_model`, `advisor_max_uses` (per-request cap),
`advisor_max_conversation_uses` (after which the loop drops the advisor and
strips its result blocks from history, since the API rejects orphaned
results), `advisor_caching` (advisor-side prompt caching; breaks even at
roughly three advisor calls per conversation, so the `"5m"` default suits an
agent loop), and `advisor_reminder_interval`. The per-turn `[usage]` line
gains one extra row per advisor call showing the advisor model's tokens,
which are billed separately from the executor's.
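
The client-side bookkeeping behind the reminder and the conversation cap can be
sketched with two counters. `AdvisorState` and its methods are hypothetical,
the limits are made-up small values, and it assumes reminders stop once the
advisor has been dropped.

```python
from dataclasses import dataclass


@dataclass
class AdvisorState:
    """Hypothetical tracker for advisor reminders and the conversation cap."""

    reminder_interval: int
    max_conversation_uses: int
    uses: int = 0
    turns_since_call: int = 0

    @property
    def active(self) -> bool:
        """False once the cap is hit and the loop should drop the advisor."""
        return self.uses < self.max_conversation_uses

    def record_turn(self, advisor_calls: int) -> bool:
        """Update the counters and report whether a reminder is due."""
        self.uses += advisor_calls
        # Any advisor call resets the idle counter.
        self.turns_since_call = 0 if advisor_calls else self.turns_since_call + 1
        return (
            self.active  # assumed: no reminders after the advisor is dropped
            and self.turns_since_call > 0
            and self.turns_since_call % self.reminder_interval == 0
        )


state = AdvisorState(reminder_interval=2, max_conversation_uses=2)
reminders = [state.record_turn(calls) for calls in (0, 0, 1, 0, 0, 1, 0, 0)]
print(reminders)  # [False, True, False, False, True, False, False, False]
print(state.active)  # False
```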

## Tests

```bash
python -m pytest
```

## Layout

```
constants.py            Config dataclass + cfg instance, prompts, derived sets
config.example.toml     template for CU_CONFIG overrides
computer_use/
  __main__.py           CLI entrypoint, build_tools(), build_system_prompt()
  loop.py               streaming sampling loop, retry, advisor/compaction wiring
  image.py              target_image_size + JPEG encode + size sanity check
  formatters.py         cache-aware screenshot pruning (interval/simple)
  render.py             terminal output (turn headers, deltas, usage, banners)
  preflight.py          macOS Screen Recording / Accessibility permission check
  trajectory.py         on-disk transcript + images + per-run scratch dir
  tools/
    base.py             Tool ABC + ToolCollection
    result.py           ToolResult + image/document content-block helpers
    computer.py         pyautogui screen control (incl. zoom, key aliasing)
    browser.py          playwright headless chromium
    batch.py            computer_batch / browser_batch
    editor.py           view/create/str_replace/insert in scratch dir
    shell.py            sandboxed bash + python with output cap
    open_app.py         `open -a ...`
sandbox/default.sb      sandbox-exec profile
dev_ui/
  assets/anthropic.css  shared design tokens for all dev UIs below
  trajectory_viewer/    streamlit transcript viewer
  tool_panel/           FastAPI tool-tester (per-tool forms, click-to-coord)
  localization_demo/    label-localization demo (resize/rescale round-trip)
```
